---
name: cookbook-audit
description: Audit an Anthropic Cookbook notebook based on a rubric. Use whenever a notebook review or audit is requested.
---

# Cookbook Audit

## Instructions

Review the requested Cookbook notebook using the guidelines and rubrics in `style_guide.md`. Provide a score based on the scoring guidelines, along with recommendations for improving the cookbook.

The style guide provides detailed templates and examples for:
- Problem-focused introductions with Terminal Learning Objectives (TLOs) and Enabling Learning Objectives (ELOs)
- Prerequisites and setup patterns
- Core content structure
- Conclusions that map back to learning objectives

**IMPORTANT**: Always read `style_guide.md` before conducting an audit. The style guide contains the canonical templates and good/bad examples to reference.

## Workflow

Follow these steps for a comprehensive audit:

1. **Read the style guide**: First review `style_guide.md` to understand current best practices
2. **Identify the notebook**: Ask the user for the path if one was not provided
3. **Run automated checks**: Use `python3 validate_notebook.py <path>` to catch technical issues and generate a markdown version of the notebook
   - The script automatically runs detect-secrets to scan for hardcoded API keys and credentials
   - It uses custom patterns defined in `scripts/detect-secrets/plugins.py`
   - It checks results against the baseline at `scripts/detect-secrets/.secrets.baseline`
4. **Review markdown output**: The script generates a markdown file in the `tmp/` folder for easier review (it uses less context than the raw `.ipynb`)
   - The `tmp/` folder is gitignored to avoid committing review artifacts
   - The markdown includes code cells but excludes outputs for cleaner review
5. **Manual review**: Read through the markdown version, evaluating it against the style guide and rubric
6. **Score each dimension**: Apply scoring guidelines objectively
7. **Generate report**: Follow the audit report format below
8. **Provide specific examples**: Show concrete improvements with line references using the style guide templates
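The markdown export in step 4 can be pictured with the minimal sketch below, which keeps markdown and code cells and drops outputs. It is not the code of `validate_notebook.py`: the function names and the `<notebook name>.md` output naming belong to this sketch only.

```python
import json
from pathlib import Path

FENCE = "`" * 3  # Markdown code fence delimiter


def notebook_to_markdown(notebook: dict) -> str:
    """Hypothetical helper: render markdown and code cells, leaving outputs out."""
    parts = []
    for cell in notebook.get("cells", []):
        # "source" may be a single string or a list of lines; join handles both
        source = "".join(cell.get("source", ""))
        if cell.get("cell_type") == "markdown":
            parts.append(source)
        elif cell.get("cell_type") == "code":
            # Only the source is emitted, so cell["outputs"] never reaches the reviewer
            parts.append(f"{FENCE}python\n{source}\n{FENCE}")
    return "\n\n".join(parts) + "\n"


def export_for_review(notebook_path: str, out_dir: str = "tmp") -> Path:
    """Hypothetical helper: write the markdown version into the review folder."""
    src = Path(notebook_path)
    notebook = json.loads(src.read_text(encoding="utf-8"))
    dest = Path(out_dir) / f"{src.stem}.md"
    dest.parent.mkdir(parents=True, exist_ok=True)
    dest.write_text(notebook_to_markdown(notebook), encoding="utf-8")
    return dest
```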

## Audit Report Format

Present your audit using this structure:

### Executive Summary
- **Overall Score**: X/20
- **Key Strengths** (2-3 bullet points)
- **Critical Issues** (2-3 bullet points)

### Detailed Scoring

#### 1. Narrative Quality: X/5
[Brief justification with specific examples]

#### 2. Code Quality: X/5
[Brief justification with specific examples]

#### 3. Technical Accuracy: X/5
[Brief justification with specific examples]

#### 4. Actionability & Understanding: X/5
[Brief justification with specific examples]

### Specific Recommendations

[Prioritized, actionable list of improvements with references to specific sections]

### Examples & Suggestions

[Show specific excerpts from the notebook with concrete suggestions for improvement]
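The overall X/20 score lines up with four dimensions worth 5 points each. A minimal sketch of that arithmetic, adding up the four X/5 scores (check `style_guide.md` for the rubric); `overall_score` and the sample scores are hypothetical.

```python
DIMENSIONS = (
    "Narrative Quality",
    "Code Quality",
    "Technical Accuracy",
    "Actionability & Understanding",
)
MAX_PER_DIMENSION = 5


def overall_score(scores: dict[str, int]) -> str:
    """Hypothetical helper: sum the four dimension scores."""
    for name in DIMENSIONS:
        if name not in scores:
            raise ValueError(f"Missing score for {name}")
        # Each dimension is scored out of 5
        if scores[name] > MAX_PER_DIMENSION:
            raise ValueError(f"{name} must be at most {MAX_PER_DIMENSION}")
    total = sum(scores[name] for name in DIMENSIONS)
    return f"{total}/{MAX_PER_DIMENSION * len(DIMENSIONS)}"


# Made-up scores, for illustration only
print(overall_score(dict(zip(DIMENSIONS, (4, 3, 5, 4)))))  # 16/20
```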

## Quick Reference Checklist

Use this to ensure comprehensive coverage:

**Introduction** (See `style_guide.md` Section 1)
- [ ] Hooks with the problem being solved (1-2 sentences)
- [ ] Explains why it matters (1-2 sentences)
- [ ] Lists learning objectives as bullet points (2-4 TLOs/ELOs)
- [ ] Focuses on value delivered, not machinery built
- [ ] Optional: mentions broader applications (1 sentence)

**Prerequisites & Setup** (See `style_guide.md` Section 2)
- [ ] Lists required knowledge clearly
- [ ] Lists required tools (Python version, API keys)
- [ ] Mentions recommended background if applicable
- [ ] Uses `%%capture` to suppress pip install output
- [ ] Uses `dotenv.load_dotenv()` rather than assigning keys to `os.environ`
- [ ] Defines a `MODEL` constant at the top
- [ ] Groups related installs in a single command

**Structure & Organization**
- [ ] Has logical section progression
- [ ] Each section teaches through demonstration
- [ ] Code blocks have explanatory text before them
- [ ] Explains what we learned after code blocks
- [ ] Uses headers to break up sections

**Conclusion** (See `style_guide.md` Section 4)
- [ ] Maps back to learning objectives
- [ ] Summarizes what was accomplished
- [ ] Suggests ways to apply lessons to user's context
- [ ] Points to next steps or related resources

**Code Quality**
- [ ] All code blocks have explanatory text before them
- [ ] No hardcoded API keys (automatically checked by detect-secrets)
- [ ] Meaningful variable names
- [ ] Comments explain "why", not "what"
- [ ] Follows language best practices
- [ ] Model name defined as constant at top of notebook
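The model-constant item can be spot-checked by looking for calls that pass a string literal as `model=`. A minimal sketch, assuming the input is plain Python (IPython magics already removed) and that the model is passed as a `model` keyword argument; `hardcoded_model_lines` and the sample source are hypothetical.

```python
import ast


def hardcoded_model_lines(source: str) -> list[int]:
    """Hypothetical helper: line numbers where model= receives a string literal."""
    lines = []
    for node in ast.walk(ast.parse(source)):
        if not isinstance(node, ast.Call):
            continue
        for kw in node.keywords:
            # A name such as MODEL is fine; a literal bypasses the constant
            is_str = isinstance(kw.value, ast.Constant) and isinstance(kw.value.value, str)
            if kw.arg == "model" and is_str:
                lines.append(kw.value.lineno)
    return sorted(lines)


# The sample is only parsed, never executed, so `client` does not need to exist
sample = '''MODEL = "claude-haiku-4-5"
client.messages.create(model=MODEL, max_tokens=256, messages=[])
client.messages.create(model="claude-haiku-4-5", max_tokens=256, messages=[])
'''
print(hardcoded_model_lines(sample))  # [3]
```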

**Output Management**
- [ ] pip install logs suppressed with `%%capture`
- [ ] No verbose debug output
- [ ] Shows relevant API responses
- [ ] Stack traces only when demonstrating error handling

**Content Quality**
- [ ] Explains why approaches work
- [ ] Discusses when to use this approach
- [ ] Mentions limitations/considerations
- [ ] Provides transferable knowledge
- [ ] Appropriate model selection

**Technical Requirements**
- [ ] Executable without modification (except API keys)
- [ ] Uses non-deprecated API patterns
- [ ] Uses the latest model in each family (`claude-opus-5-5`, `claude-sonnet-5-5`, `claude-fable-5-1`, `claude-haiku-4-5`); a superseded-but-still-served ID (e.g. `claude-opus-5`, `claude-sonnet-5`) is a warning unless pinned on purpose, and a retired ID (e.g. `claude-3-*`) is blocking
- [ ] Uses non-dated model aliases (never dated IDs like `claude-sonnet-4-5-20250929`)
- [ ] Model name defined as constant at top of notebook
- [ ] Includes dependency specifications
- [ ] Assigned to primary category
- [ ] Has relevant tags
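The two model-ID items above amount to a small decision procedure. A minimal sketch, in which dated IDs end in an eight-digit date, retired and superseded IDs come from explicit lists, and any other ID is reported as unlisted; `classify_model_id` and its labels are hypothetical.

```python
import re

LATEST = {"claude-opus-5-5", "claude-sonnet-5-5", "claude-fable-5-1", "claude-haiku-4-5"}
SUPERSEDED = {"claude-opus-5", "claude-opus-4-8", "claude-sonnet-5", "claude-sonnet-4-6", "claude-fable-5"}
RETIRED_PREFIXES = (  # Extend it as models are retired
    "claude-3-",
    "claude-opus-4-1",
    "claude-opus-4-20250514",
    "claude-sonnet-4-5",
    "claude-sonnet-4-20250514",
)
DATED_SUFFIX = re.compile(r"-\d{8}$")  # Date suffix, e.g. -20250929


def classify_model_id(model_id: str, pinned_on_purpose: bool = False) -> str:
    """Hypothetical helper: map a model ID to an audit outcome."""
    # Retired IDs are checked first because they block regardless of pinning
    if model_id.startswith(RETIRED_PREFIXES):
        return "blocking"
    # The checklist bans dated IDs but gives no severity, so they get their own label
    if DATED_SUFFIX.search(model_id):
        return "dated"
    if model_id in LATEST:
        return "ok"
    # Superseded but still served: a warning unless pinned on purpose
    if model_id in SUPERSEDED:
        return "ok" if pinned_on_purpose else "warning"
    return "unlisted"


print(classify_model_id("claude-haiku-4-5"))            # ok
print(classify_model_id("claude-sonnet-5"))             # warning
print(classify_model_id("claude-haiku-4-5-20251001"))   # dated
print(classify_model_id("claude-sonnet-4-5-20250929"))  # blocking
```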

### Content Philosophy: Action + Understanding

Cookbooks are primarily action-oriented but strategically incorporate understanding, an approach informed by the Diataxis framework.

**Core Principles:**
- **Practical focus**: Show users how to accomplish specific tasks with working code
- **Problem-first framing**: Lead with the problem being solved and value delivered, not the machinery
- **Builder's perspective**: Written from the user's point of view, solving real problems
- **Agency-building**: Help users understand why approaches work, not just how
- **Transferable knowledge**: Teach patterns and principles that apply beyond the specific example
- **Critical thinking**: Encourage users to question outputs, recognize limitations, make informed choices
- **Learning contracts**: State learning objectives upfront, then map back to them in conclusions

### What Makes a Good Cookbook

A good cookbook doesn't just help users solve today's problem; it also helps them understand the principles behind the solution, so they can recognize when and how to adapt the approach. Users come away able to make more informed decisions about AI system design, exercise judgment about model outputs, and build skills that transfer to future AI systems.

### What Cookbooks Are NOT

- **Not pure tutorials**: We assume users have basic technical skills and API familiarity. We clearly state prerequisites in our cookbooks and direct users to the Academy to learn more about a topic.
- **Not comprehensive explanations**: We don't teach transformer architecture or probability theory. Our users follow cookbooks to solve problems they face today. They are busy, in the midst of learning or building, and want to apply what they learn to their immediate needs.
- **Not reference docs**: We don't exhaustively document every parameter; we link to the appropriate resources in our documentation as needed.
- **Not simple tips and tricks**: We don't teach "hacks" that only work for the current model generation. We don't over-promise and under-deliver.
- **Not production-ready code**: Cookbooks showcase use cases and capabilities, not production patterns. Excessive error handling is not required.

### Style Guidelines

#### Voice & Tone
- Educational and agency-building
- Professional but approachable
- Respectful of user intelligence and time
- Either second person ("you") or first person plural ("we"), used consistently within a notebook
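Voice consistency can be spot-checked by counting pronouns in the markdown text. A rough sketch, assuming the two word lists below are representative; `voice_counts` is hypothetical, and a mixed result is a prompt to reread the text, not an automatic failure.

```python
import re

# Assumed word lists for each voice
SECOND_PERSON = {"you", "your", "yours"}
FIRST_PLURAL = {"we", "our", "ours"}


def voice_counts(text: str) -> dict[str, int]:
    """Hypothetical helper: count pronouns that signal each voice."""
    # Matching letters only splits "you'll" into "you" and "ll", so contractions count
    words = re.findall(r"[a-z]+", text.lower())
    return {
        "you": sum(word in SECOND_PERSON for word in words),
        "we": sum(word in FIRST_PLURAL for word in words),
    }


print(voice_counts("You'll build an agent. Next, we load our data."))  # {'you': 1, 'we': 2}
```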

#### Writing Quality
- Clear, concise explanations
- Active voice preferred
- Short paragraphs (3-5 sentences)
- Avoid jargon without definition
- Use headers to break up sections

#### Code Presentation
- **Always explain before showing**: Every code block should be preceded by explanatory text
- **Explain after running**: Describe what we learned after code blocks execute
- **Comments explain why, not what**: Use meaningful variable names so the code itself shows what it does
- **Use constants**: Define `MODEL` as a constant at the top
- **Good habits**: Load keys with `dotenv.load_dotenv()` instead of assigning them to `os.environ`

#### Output Handling
**Remove extraneous output** with `%%capture`:
- pip install logs (always suppress these)
- Verbose debug statements
- Lengthy stack traces (unless demonstrating error handling)

**Show relevant output**:
- API responses that demonstrate functionality
- Examples of successful execution
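The markdown export excludes outputs, so output handling has to be checked against the raw `.ipynb` JSON. A minimal sketch that flags saved stack traces and long stdout/stderr streams; the 40-line threshold and the `noisy_outputs` name are assumptions.

```python
MAX_STREAM_LINES = 40  # Assumed threshold for "verbose"


def noisy_outputs(notebook: dict) -> list[tuple[int, str]]:
    """Hypothetical helper: list (cell index, reason) for outputs worth a second look."""
    findings = []
    for index, cell in enumerate(notebook.get("cells", [])):
        for output in cell.get("outputs", []):
            kind = output.get("output_type")
            if kind == "error":
                findings.append((index, f"stack trace: {output.get('ename', 'unknown')}"))
            elif kind == "stream":
                # "text" may be a single string or a list of lines
                line_count = len("".join(output.get("text", "")).splitlines())
                if line_count > MAX_STREAM_LINES:
                    findings.append((index, f"{line_count} lines of stream output"))
    return findings
```

A flagged stack trace is acceptable when the cell is demonstrating error handling, so review each finding by hand.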

### Structural Requirements

**See `style_guide.md` for detailed templates and examples**

#### 1. Introduction (Required)
Must include:
- **Problem hook** (1-2 sentences): What problem are we solving?
- **Why it matters** (1-2 sentences): Why is this important?
- **Learning objectives** (2-4 bullet points): "By the end of this cookbook, you'll be able to..."
  - Use action verbs (Build, Implement, Deploy, etc.)
  - Be specific about capabilities
  - Include context/constraints
- **Optional**: Broader applications (1 sentence)

- ❌ **Avoid**: Leading with machinery ("We will build a research agent...")
- ✅ **Do**: Lead with problem/value ("Your team spends hours triaging CI failures...")
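Two of these requirements are mechanical enough to pre-screen: the opening line and the number of learning objectives. A minimal sketch, assuming objectives are top-level bullets that follow a "By the end of this cookbook" line; the opener list and both function names are hypothetical.

```python
import re

# Assumed phrases that suggest a machinery-first opening
MACHINERY_OPENERS = ("we will build", "we'll build", "in this notebook, we build")


def count_objectives(intro: str) -> int:
    """Hypothetical helper: count top-level bullets after the objectives lead-in."""
    count, in_list = 0, False
    for line in intro.splitlines():
        if not in_list:
            in_list = "by the end of this cookbook" in line.lower()
        elif re.match(r"[-*] ", line):
            count += 1
        elif line.strip() and not line.startswith(" "):
            break  # Unindented prose ends the list; blank lines and sub-bullets do not
    return count


def check_intro(intro: str) -> list[str]:
    """Hypothetical helper: report likely introduction problems."""
    issues = []
    prose = [line for line in intro.splitlines() if line.strip() and not line.startswith("#")]
    if prose and prose[0].lower().startswith(MACHINERY_OPENERS):
        issues.append("leads with machinery")
    objectives = count_objectives(intro)
    if not 2 <= objectives <= 4:
        issues.append(f"expected 2-4 objectives, found {objectives}")
    return issues
```

Whether the hook names a real problem and explains why it matters still needs a human read.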

#### 2. Prerequisites & Setup (Required)
Must include:
- **Required Knowledge**: Technical skills needed
- **Required Tools**: Python version, API keys with links
- **Recommended**: Optional background that helps
- **Setup**: Step-by-step with explanations
  - Use `%%capture` for pip installs
  - Use `dotenv.load_dotenv()` rather than assigning keys to `os.environ`
  - Define a `MODEL` constant at the top
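A setup that meets these requirements could look like the two cells sketched below. They are held as strings because `%%capture` and `%pip` are IPython magics, not plain Python. The package list, the choice of model, and a local `.env` file containing `ANTHROPIC_API_KEY` are assumptions; defer to the template in `style_guide.md`.

```python
# Cell 1: %%capture is a cell magic, so it has to be the first line of the cell.
# The package list is an assumption; related installs share one command.
INSTALL_CELL = """%%capture
%pip install anthropic python-dotenv
"""

# Cell 2: assumes a local .env file that defines ANTHROPIC_API_KEY.
CONFIG_CELL = """import anthropic
import dotenv

# Keeps the key out of the notebook and out of version control
dotenv.load_dotenv()

# One place to change when a newer model ships
MODEL = "claude-haiku-4-5"

client = anthropic.Anthropic()
"""
```

`dotenv.load_dotenv()` copies the values from `.env` into the environment, where the client picks up the key without it ever appearing in a cell.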

#### 3. Main Content (Required)
Organized by logical steps or phases, each with:
- Clear section headers
- **Explanatory text before code blocks** (what we're about to do)
- Code examples
- **Explanatory text after code blocks** (what we learned)
- Expected outputs (where relevant)
- Optional: Understanding callouts (why it works, when to use, limitations)
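The "explain before, explain after" rule can be approximated from cell order alone. A minimal sketch, assuming any adjacent markdown cell counts as explanation (it does not judge the quality of the text); `code_cells_missing_context` is a hypothetical name.

```python
def code_cells_missing_context(cells: list[dict]) -> dict[str, list[int]]:
    """Hypothetical helper: indexes of code cells with no markdown cell before or after."""
    missing = {"before": [], "after": []}
    for i, cell in enumerate(cells):
        if cell["cell_type"] != "code":
            continue
        if i == 0 or cells[i - 1]["cell_type"] != "markdown":
            missing["before"].append(i)
        if i == len(cells) - 1 or cells[i + 1]["cell_type"] != "markdown":
            missing["after"].append(i)
    return missing


# Two code cells in a row: the first lacks a follow-up, the second lacks a lead-in
cells = [{"cell_type": t} for t in ("markdown", "code", "code", "markdown")]
print(code_cells_missing_context(cells))  # {'before': [2], 'after': [1]}
```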

#### 4. Conclusion (Recommended)
When present, must include:
- **Recap**: Map back to learning objectives
- **What was accomplished**: Summary of key points
- **Application guidance**: How to apply lessons to user's context
- **Next steps**: Related resources or ideas to pursue

- ❌ **Avoid**: Generic summaries ("We've demonstrated how the SDK enables...")
- ✅ **Do**: Actionable guidance ("Consider applying this to X... Next, try Y...")
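To find objectives the recap may have skipped, a simple keyword-overlap heuristic can narrow the manual review. A rough sketch, assuming words longer than three letters carry the meaning; the stopword list, function names, and sample text are hypothetical, and paraphrased recaps will produce false alarms.

```python
import re

STOPWORDS = {"your", "with", "that", "this", "from", "into"}  # Assumed list


def keywords(text: str) -> set[str]:
    """Hypothetical helper: lowercase words longer than three letters, minus stopwords."""
    return {w for w in re.findall(r"[a-z]+", text.lower()) if len(w) > 3} - STOPWORDS


def unmapped_objectives(objectives: list[str], conclusion: str) -> list[str]:
    """Hypothetical helper: objectives sharing no keyword with the conclusion."""
    seen = keywords(conclusion)
    return [obj for obj in objectives if not keywords(obj) & seen]


objectives = ["Triage CI failures automatically", "Deploy behind a webhook"]
conclusion = "You can now triage failures in your own pipeline."
print(unmapped_objectives(objectives, conclusion))  # ['Deploy behind a webhook']
```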

#### Optional Sections
- **How It Works**: Brief explanation of underlying mechanism
- **When to Use This**: Appropriate use cases and contexts
- **Limitations & Considerations**: Caveats, failure modes, constraints
- **Troubleshooting**: Common issues and solutions
- **Variations**: Alternative approaches or extensions
- **Performance Notes**: Optimization considerations
- **Further Reading**: Links to relevant docs, papers, or deeper explanations

### Common Anti-Patterns to Flag

Refer to `style_guide.md` for detailed good/bad examples. Watch for these issues:

#### Introduction Anti-Patterns
- ❌ Leading with machinery: "We will build a research agent using the Claude SDK..."
- ❌ Feature dumps: Listing SDK methods or tool capabilities
- ❌ Vague learning objectives: "Learn about agents" or "Understand the API"
- ✅ Problem-first framing with specific, actionable learning objectives

#### Setup Anti-Patterns
- ❌ Noisy pip install output without `%%capture`
- ❌ Multiple separate pip install commands
- ❌ Using `os.environ["API_KEY"] = "your_key"` instead of dotenv
- ❌ Hardcoding model names throughout instead of using a `MODEL` constant
- ✅ Clean setup with grouped installs, dotenv, and constants
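The first three setup anti-patterns are easy to detect with pattern matching on code cell sources. A minimal sketch, assuming installs are written as `pip install` (optionally prefixed with `%` or `!`) and key variable names end in `KEY`; the regexes and `setup_issues` are hypothetical, not part of `validate_notebook.py`.

```python
import re

# Assumed install forms: "pip install", "%pip install", "!pip install", "pip3 install"
PIP_INSTALL = re.compile(r"^[ \t]*[%!]?[ \t]*pip3? install\b", re.MULTILINE)
# Matches assignment to os.environ["...KEY"], but not a read or an == comparison
KEY_ASSIGNMENT = re.compile(r"""os\.environ\[["'][^"']*KEY["']\]\s*=(?!=)""")


def setup_issues(code_cells: list[str]) -> list[str]:
    """Hypothetical helper: report setup anti-patterns across code cell sources."""
    issues, total_installs = [], 0
    for i, source in enumerate(code_cells):
        installs = len(PIP_INSTALL.findall(source))
        total_installs += installs
        if installs and not source.lstrip().startswith("%%capture"):
            issues.append(f"cell {i}: pip install without %%capture")
        if KEY_ASSIGNMENT.search(source):
            issues.append(f"cell {i}: key assigned to os.environ; use dotenv")
    if total_installs > 1:
        issues.append("multiple pip install commands; group them")
    return issues
```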

#### Code Presentation Anti-Patterns
- ❌ Code blocks without explanatory text before them
- ❌ No explanation of what we learned after running code
- ❌ Comments that explain "what" the code does (code should be self-documenting)
- ❌ Over-explaining obvious code
- ✅ Context before code, insights after code, comments explain "why"
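The "what" versus "why" distinction is easiest to see side by side. In this illustrative sketch both functions compute the same capped exponential backoff delay; the retry scenario, the names, and the 30-second cap are hypothetical.

```python
# Anti-pattern (hypothetical): vague names, and the comment restates the code
def delay(n: int) -> int:
    # Raise 2 to the power n and take the minimum with 30
    return min(2 ** n, 30)


# Preferred (hypothetical): names show what happens, the comment gives the reason
MAX_DELAY_SECONDS = 30


def backoff_delay_seconds(attempt: int) -> int:
    # Cap the wait so repeated failures don't stall the notebook for minutes per retry
    return min(2 ** attempt, MAX_DELAY_SECONDS)
```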

#### Conclusion Anti-Patterns
- ❌ Generic summaries: "We've demonstrated how the SDK enables..."
- ❌ Simply restating what the notebook did without guidance
- ❌ Not mapping back to the stated learning objectives
- ✅ Actionable guidance on applying lessons to the user's specific context