# 1. Introduction

Purpose: Frame the notebook around the problem being solved and the value delivered, not the machinery being built.

### Structure

- Hook with the problem (1-2 sentences)
- Why it matters (1-2 sentences)
- What you'll be able to do (2-4 bullet points as learning objectives)
- Optional: What this unlocks (1 sentence on broader applications)

You can lead with a problem or with the value delivered, but not with the machinery. List Terminal Learning Objectives (TLOs, what the reader can do by the end) and Enabling Learning Objectives (ELOs, the supporting skills that get them there) upfront, then map back to them in the conclusion. This creates a learning contract with the reader.

Good:

Your engineering team's GitHub Actions workflows fail for dozens of reasons: flaky tests, dependency conflicts, infrastructure issues, or real bugs.

Manually triaging which failures need immediate attention versus which can wait wastes hours of senior engineer time every week. 

An AI observability agent can monitor your CI/CD pipelines 24/7, distinguish signal from noise, and escalate only what matters, cutting manual triage time by 60-80% while ensuring critical failures never slip through.

Bad (leads with the machinery and lists API features instead of outcomes):

In this notebook we will build a research agent. Research agents are useful because they can search the internet and analyze information. We will use the Claude Code SDK to create an agent with the WebSearch tool.

You will learn how to:
- Use the `query()` function
- Set up a `ClaudeSDKClient`
- Enable the WebSearch tool
- Handle multi-turn conversations

### Template

```
## Introduction

[2-3 sentences: What's the problem? Why is it hard/important?]

[1-2 sentences: Why solving this problem matters / what value it unlocks]

**By the end of this cookbook, you'll be able to:**
- [Action verb] [specific capability] [context/constraint]
- [Action verb] [specific capability] [context/constraint]
- [Action verb] [specific capability] [context/constraint]
- [Optional 4th point for advanced outcome]

[1-2 sentences: How this pattern extends to other use cases]
```
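The objective rules in this template can be partly checked by a script. This is a minimal sketch, assuming the introduction uses the template's header line verbatim and `- ` bullets. The function names and the list of "machinery" openers are hypothetical; the openers are borrowed from the Bad example in this section.

```python
OBJECTIVES_HEADER = "**By the end of this cookbook, you'll be able to:**"

# Assumption: these openers usually describe API usage rather than outcomes.
MACHINERY_OPENERS = ("use ", "set up ", "enable ")


def extract_objectives(intro: str) -> list[str]:
    """Hypothetical helper: return the bullets that directly follow the header."""
    _, found, rest = intro.partition(OBJECTIVES_HEADER)
    if not found:
        return []
    objectives = []
    for line in rest.strip().splitlines():
        if not line.startswith("- "):
            break  # the first non-bullet line ends the list
        objectives.append(line[2:].strip())
    return objectives


def check_objectives(intro: str) -> list[str]:
    """Hypothetical helper: report a wrong bullet count or machinery-first wording."""
    objectives = extract_objectives(intro)
    issues = []
    if not 2 <= len(objectives) <= 4:
        issues.append(f"expected 2-4 objectives, found {len(objectives)}")
    for objective in objectives:
        if objective.lower().startswith(MACHINERY_OPENERS):
            issues.append(f"leads with machinery: {objective}")
    return issues


bad_intro = OBJECTIVES_HEADER + "\n- Use the `query()` function\n"
print(check_objectives(bad_intro))
```

Treat any hit as a prompt to reread the objective, since an opener like "Use" can still describe a real outcome.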

# 2. Prerequisites & Setup
List the general requirements a reader needs in order to complete the project successfully. These include both software requirements (e.g. `python>=3.11`, `anthropic>=0.71`) and non-software requirements (e.g. working knowledge of Python, familiarity with RAG architecture).

When installing packages with pip, put `%%capture` on the first line of the cell so the `pip install` output, which can be very noisy, is not printed to the Jupyter cell output.

```markdown
## Prerequisites

Before following this guide, ensure you have the following:

* [Must-have knowledge/tools - without these, the cookbook won't work]


## Setup

[Step-by-step instructions with explanations]
[Prefer `dotenv` over `os.setenv`]
```

Good:
```python
%%capture
%pip install -U anthropic scikit-learn voyageai python-dotenv

# --- next cell ---

import anthropic
import dotenv

# Teaches good habits: secrets stay in .env, not in the notebook
dotenv.load_dotenv()

# A constant model name is easier to change
MODEL = "claude-haiku-4-5"

client = anthropic.Anthropic()
```

Bad:

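```python
# Noisy: no %%capture, and one install command per package
%pip install anthropic
%pip install foo
%pip install bar
%pip install baz
%pip install this
%pip install that

# --- next cell ---

import os

from anthropic import Anthropic

# Teaches bad habits: the API key is hardcoded in the notebook
os.environ["ANTHROPIC_API_KEY"] = "YOUR_ANTHROPIC_API_KEY"

# Redundant: the client already reads ANTHROPIC_API_KEY from the environment
client = Anthropic(api_key=os.getenv("ANTHROPIC_API_KEY"))
```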
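The habits in the Bad example are regular enough to spot with pattern matching. This is a minimal sketch, assuming each code cell's source is available as a single string. The `check_setup_cells` helper and its regular expressions are hypothetical and cover only the patterns shown in this section.

```python
import re

# Assumption: these two patterns are enough to catch the habits shown in the Bad example.
HARDCODED_KEY = re.compile(r"""os\.environ\[\s*["']ANTHROPIC_API_KEY["']\s*\]\s*=(?!=)""")
REDUNDANT_KEY = re.compile(r"api_key\s*=\s*os\.(getenv|environ)")


def check_setup_cells(cells: list[str]) -> list[str]:
    """Hypothetical helper: report setup habits this guide discourages."""
    issues = []
    for index, cell in enumerate(cells):
        lines = cell.splitlines()
        pip_lines = [line for line in lines if line.strip().startswith("%pip install")]
        # A cell magic such as %%capture belongs on the first line of the cell.
        if pip_lines and not lines[0].startswith("%%capture"):
            issues.append(f"cell {index}: pip output not captured")
        if len(pip_lines) > 1:
            issues.append(f"cell {index}: combine pip installs into one line")
        if HARDCODED_KEY.search(cell):
            issues.append(f"cell {index}: API key set in the notebook")
        if REDUNDANT_KEY.search(cell):
            issues.append(f"cell {index}: redundant api_key argument")
    return issues


bad_cells = [
    "%pip install anthropic\n%pip install foo",
    'os.environ["ANTHROPIC_API_KEY"] = "YOUR_ANTHROPIC_API_KEY"',
]
print(check_setup_cells(bad_cells))
```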

### Template

```markdown
## Prerequisites

Before following this guide, ensure you have:

**Required Knowledge:**
- Python fundamentals - comfortable with functions, loops, and basic data structures
- Basic understanding of APIs and JSON

**Required Tools:**
- Python 3.11 or higher
- Anthropic API key ([get one here](https://platform.claude.com))

**Recommended:**
- Familiarity with async/await patterns in Python
- Basic knowledge of RAG architecture concepts

## Setup

First, install the required dependencies:

~~~python
%%capture
%pip install -U anthropic scikit-learn numpy python-dotenv
~~~

**Note:** Ensure your `.env` file contains `ANTHROPIC_API_KEY=your_key_here`.

Load your environment variables and configure the client:

~~~python
import anthropic
from dotenv import load_dotenv

load_dotenv()

MODEL = "claude-sonnet-5-5"

client = anthropic.Anthropic()
~~~
```


# 3. Core Cookbook Sections
Each feature/concept gets its own section that teaches through demonstration, not documentation.

You may wish to include an architecture overview, show an entire project, or build toward a larger one. Feel free to include visuals to help break up long content. Prefer inline images over linking to external content. 

Avoid feature dumps, over-explaining the obvious, and code without context. 

Before each code block, explain what it is about to do. After it runs, explain what the reader just learned.
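One rough way to audit this rule is to check that every code cell sits between two markdown cells. This is a minimal sketch, assuming the standard `.ipynb` layout, where the `cells` list holds entries with a `cell_type` field. The `find_unexplained_code` helper is hypothetical, and it checks only that prose is present, not that it is any good.

```python
def find_unexplained_code(cells: list[dict]) -> list[tuple[int, str]]:
    """Hypothetical helper: return (cell index, side) where explanation is missing."""
    types = [cell["cell_type"] for cell in cells]
    missing = []
    for index, cell_type in enumerate(types):
        if cell_type != "code":
            continue
        # Assumption: an adjacent markdown cell counts as an explanation.
        if index == 0 or types[index - 1] != "markdown":
            missing.append((index, "before"))
        if index == len(types) - 1 or types[index + 1] != "markdown":
            missing.append((index, "after"))
    return missing


notebook = {
    "cells": [
        {"cell_type": "markdown"},
        {"cell_type": "code"},
        {"cell_type": "code"},
        {"cell_type": "markdown"},
    ]
}
print(find_unexplained_code(notebook["cells"]))  # [(1, 'after'), (2, 'before')]
```

Back-to-back code cells are flagged on purpose, although a reviewer may decide that two short cells form one logical step.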

# 4. Conclusion
Conclusions should map back to the learning objectives and direct readers to further reading, links, or ideas to pursue.

Good:
```
## Recap of what we did in this guide

In this guide, we explored how to build MCP tools that can be called programmatically via the SDK, enabling scalable and fault-tolerant workflows. We covered:

* Setting up the MCP Server
* An unoptimized example
* A better example
* Considerations for production use cases 

You can further apply these lessons in real projects. Consider the following:

1. Add additional observability through X and Y
2. Consider the performance characteristics of this problem at scale

And so on...
```
Bad:

This puts little emphasis on how readers can apply what they have learned to their own context.
```
We've demonstrated how the Claude Code SDK enables you to build sophisticated multi-agent systems
```
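Whether a conclusion maps back to the learning objectives can be approximated with keyword overlap. This is a minimal sketch, assuming the objectives are already available as a list of strings. The helper names, the stopword list, and the sample objectives are hypothetical.

```python
import re

# Assumption: a small stopword list is enough for short objective bullets.
STOPWORDS = {"the", "and", "for", "with", "how", "you", "your"}


def keywords(text: str) -> set[str]:
    """Hypothetical helper: lowercase words of three or more letters, minus stopwords."""
    words = re.findall(r"[a-z]+", text.lower())
    return {word for word in words if len(word) >= 3} - STOPWORDS


def unmapped_objectives(objectives: list[str], conclusion: str) -> list[str]:
    """Hypothetical helper: return objectives sharing no keyword with the conclusion."""
    conclusion_words = keywords(conclusion)
    return [item for item in objectives if not keywords(item) & conclusion_words]


objectives = ["Configure an MCP server", "Coordinate multi-agent systems"]
conclusion = (
    "We've demonstrated how the Claude Code SDK enables you to build "
    "sophisticated multi-agent systems"
)
print(unmapped_objectives(objectives, conclusion))  # ['Configure an MCP server']
```

Overlap is a weak signal because it misses synonyms and rewards repeated words, so an empty result still calls for a human read.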

